# How Config works
Source: https://claude.com/docs/government/config/overview

Config levels in Claude for Government: how tenant, directory group, and organization settings combine, what locks do, and when changes reach members.

> **Who this is for:** Tenant administrators and organization owners who set product behavior for the people they manage.

The Config page is where you set product behavior, such as session limits, which products members get, and telemetry, for the people you manage. To open it, go to **Settings > Config** in the admin portal. The same page appears at both the tenant and the organization level, with the same list of settings. For the settings themselves, see [Available settings](/docs/government/config/settings).

Video: Config essentials (1 min 44 s). Narrated with an AI-generated voice, with on-screen captions.

[Transcript](/docs/government/video-walkthroughs#config-essentials)

## How settings are applied

Each setting is resolved through a chain of levels, and a value set at any level becomes the starting point for the levels below it:

1. The Anthropic default
2. Your tenant
3. [Tenant-wide group settings](#group-specific-settings)
4. The organization
5. [Organization group settings](#group-specific-settings)

Expand a setting to see its chain view, which shows the value in effect and where it came from. Settings that may contain secrets, such as telemetry headers, are never echoed back in the chain view. You see that a value is set, but not what it is.
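
The chain can be pictured as an ordered list that is read from top to bottom. This is a minimal sketch of a chain view, assuming a setting where a lower level's value replaces the one above it. The level keys, the `chain_view` function, the mask text, and the sample values are hypothetical and are not part of the product.

```python
# Hypothetical model of the chain, ordered from least to most specific.
CHAIN = ["anthropic", "tenant", "tenant_group", "organization", "org_group"]
MASK = "(set)"  # Assumed placeholder text for a hidden value.


def chain_view(values, secret=False):
    """Return the value to display and the level it came from."""
    source = None
    for level in CHAIN:
        if level in values:  # Levels that set nothing are skipped.
            source = level
    if source is None:
        return None, None
    # A secret shows that it is set and where, but not what it is.
    return (MASK if secret else values[source]), source


hosts = {"tenant": ["a.example"], "organization": ["b.example"]}
print(chain_view(hosts))  # (['b.example'], 'organization')

headers = {"tenant": "placeholder-token"}
print(chain_view(headers, secret=True))  # ('(set)', 'tenant')
```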

### Setting kinds

Each setting has a fixed kind, which decides how its values combine across the chain:

* A **simple value** is replaced at each level, and the most specific level that set it wins. Most settings work this way, including lists of values such as network hosts, where a lower level's list replaces the one above it.
* A **restriction** is a limit that each level below the tenant can make tighter, but not looser, than what the levels above it set. The tightest of those values takes effect, except that values set below a [lock](#locks) don't apply. For example, if the tenant sets a session idle timeout of 30 minutes, an organization can set 15 minutes, but setting 60 minutes has no effect.
* A **collection** accumulates entries from each level. Connectors and plugins work this way.
* A **product switch**, such as **Claude Desktop**, turns a whole product on or off. Once an administrator turns the product off at any level that applies to a person, turning it on at a lower level has no effect.
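
The four kinds differ only in how they combine the values along the chain. A minimal sketch of each rule, ignoring locks and assuming that a smaller number is the tighter restriction. All function names, level keys, and entries are hypothetical.

```python
# Hypothetical model of the four setting kinds. Locks are not modeled.
CHAIN = ["anthropic", "tenant", "tenant_group", "organization", "org_group"]


def set_values(values, levels):
    """Values set at the given levels, in chain order."""
    return [values[level] for level in levels if level in values]


def resolve_simple(values):
    # The most specific level that set a value wins.
    return set_values(values, CHAIN)[-1]


def resolve_restriction(values):
    # The tenant value replaces the default; lower levels can only tighten it.
    base = set_values(values, CHAIN[:2])[-1]
    # Assumption: a smaller number is tighter, as with a timeout.
    return min([base] + set_values(values, CHAIN[2:]))


def resolve_collection(values):
    # Entries accumulate from each level.
    return [e for group in set_values(values, CHAIN) for e in group]


def resolve_switch(values):
    admin = set_values(values, CHAIN[1:])  # Levels an administrator controls.
    # Any administrator's off wins; with nothing set, the default applies.
    return all(admin) if admin else values["anthropic"]


print(resolve_simple({"tenant": ["a"], "organization": ["b"]}))      # ['b']
print(resolve_restriction({"tenant": 30, "organization": 15}))       # 15
print(resolve_restriction({"tenant": 30, "organization": 60}))       # 30
print(resolve_collection({"tenant": ["a"], "organization": ["b"]}))  # ['a', 'b']
print(resolve_switch({"tenant": False, "organization": True}))       # False
```

The same two lists give `['b']` as a simple value and `['a', 'b']` as a collection, so the kind of the setting, not the shape of its value, decides the result.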

### Locks

A **lock** prevents levels below from changing a setting. To lock a setting on the tenant Config page or at either group level, expand it, choose **Must use this value**, and save. Levels below then see it marked **Locked by** your level and can't change it. Any value a lower level had previously set is ignored while your lock is in place, and it comes back into effect if you later remove the lock. Settings that [only a tenant administrator can set](#what-differs-between-the-tenant-and-organization-levels) don't need a lock.

How far a lock reaches depends on where you set it:

* **On the tenant Config page**, the lock reaches everyone in the tenant. The setting becomes read-only for every organization and at both group levels.
* **On a tenant-wide group setting**, the lock reaches the people that group's settings apply to. They get the locked value even if their organization has set a different one, and organizations cannot set their own value for that group while the lock is in place. Other people in those organizations are not affected.
* **On an organization group setting**, the lock reaches the people that group's settings apply to. Only the [**Allowed connectors**](/docs/government/config/settings#member-added-connectors), **Approved plugin sources**, and **Blocked plugin sources** lists can be locked there.
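
One way to think about a lock is that it cuts the chain off at the locked level without deleting anything below it. A minimal sketch, assuming a simple-value setting. The `resolve` function, level keys, and sample values are hypothetical.

```python
# Hypothetical model of locks on a simple-value setting.
CHAIN = ["anthropic", "tenant", "tenant_group", "organization", "org_group"]
GROUP_LEVELS = {"tenant_group", "org_group"}


def resolve(values, locks, group_applies):
    """Resolve a simple value for one person."""
    # Group levels count only when the group's settings apply to this person.
    chain = [lv for lv in CHAIN if group_applies or lv not in GROUP_LEVELS]
    for index, level in enumerate(chain):
        if level in locks:
            chain = chain[: index + 1]  # Ignore every level below the lock.
            break
    return [values[lv] for lv in chain if lv in values][-1]


values = {"tenant": "T", "tenant_group": "G", "organization": "O"}

print(resolve(values, {"tenant"}, group_applies=True))         # T
print(resolve(values, {"tenant_group"}, group_applies=True))   # G
print(resolve(values, {"tenant_group"}, group_applies=False))  # O
print(resolve(values, set(), group_applies=True))              # O
```

The last call has no lock, so the organization's stored value is back in effect.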

A group lock does not keep anyone on that group's settings. If someone in the group also belongs to a higher-priority group that has any configuration, the higher-priority group's settings apply to them instead and the lock does not, as described under [When someone belongs to more than one group](#when-someone-belongs-to-more-than-one-group).

**Locked by Anthropic** means that Anthropic applied the lock at the application level, rather than your own tenant. It appears on features that are not available in Claude for Government, and only Anthropic can change or unlock those settings.

## Group-specific settings

In addition to setting values for your whole tenant or organization, you can set values for the members of a directory group. A directory group is a group that your identity provider has pushed to Claude for Government over SCIM, as described on the [Identity and access](/docs/government/tenant-admin/identity-and-access) page.

A group's settings can be tenant-wide or scoped to one organization:

* **Tenant-wide group settings** sit between the tenant and the organization in the chain. Tenant administrators manage these.
* **Organization group settings** apply only to people who are members of both the group and the organization. Organization owners manage these for their own organization.

To edit settings for a group, choose the group in the scope bar on the Config page. The scope bar shows whose settings you are editing, and groups appear in it once your directory has pushed them. To add connectors for a group's members, see [Who receives a connector](/docs/government/connectors/overview#who-receives-a-connector).

> [!NOTE]
>
> The **Organization instructions**, **Organization Analytics connector**, **Analytics API**, and **Tenant usage keys** settings can be set at the tenant and organization levels, but not at either group level. Settings that [only a tenant administrator can set](#what-differs-between-the-tenant-and-organization-levels) can't be set for a group.

### Turn a feature on for one group

How you give a feature to one group and nobody else depends on the setting:

* **A simple value, such as Code in Claude Desktop**: turn the feature off on the organization's Config page, then choose the group in the scope bar on that page and turn it on.
* **A product switch that is off until a level turns it on, such as Claude Code**: leave it unset for the tenant and the organization, and turn it on for the group. If the switch is saved as off at the tenant or the organization, that value takes priority over the group's, so [reset](#working-with-the-list) it there first.

To do this for every organization at once, make the same changes on the tenant Config page and choose **Must use this value** for the group, so that an organization's own value can't override it. You can't also lock the feature off for everyone else, because that lock would apply to the group too. As a result, an organization can still turn the feature on for its own members.
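
These recipes can be checked by resolving the setting once for a group member and once for someone outside the group. A minimal sketch, where the helper functions and level keys are hypothetical and `True` means the feature is on.

```python
# Hypothetical model for giving a feature to one group.
CHAIN = ["anthropic", "tenant", "tenant_group", "organization", "org_group"]


def applicable(values, in_group, locked_at=None):
    """(level, value) pairs that count for this person."""
    chain = [lv for lv in CHAIN if in_group or not lv.endswith("_group")]
    if locked_at in chain:
        chain = chain[: chain.index(locked_at) + 1]  # Drop levels below the lock.
    return [(lv, values[lv]) for lv in chain if lv in values]


def simple(values, in_group, locked_at=None):
    return applicable(values, in_group, locked_at)[-1][1]


def switch(values, in_group):
    admin = [v for lv, v in applicable(values, in_group) if lv != "anthropic"]
    return all(admin) if admin else values["anthropic"]


# Simple value: off for the organization, on for the group.
simple_cfg = {"organization": False, "org_group": True}
print(simple(simple_cfg, True), simple(simple_cfg, False))  # True False

# Product switch that starts off: set it only for the group.
switch_cfg = {"anthropic": False, "org_group": True}
print(switch(switch_cfg, True), switch(switch_cfg, False))  # True False

# A saved off at the organization blocks the group's on.
print(switch({**switch_cfg, "organization": False}, True))  # False

# Every organization at once: the group needs its lock to beat an organization's off.
wide_cfg = {"tenant": False, "tenant_group": True, "organization": False}
print(simple(wide_cfg, True))                  # False
print(simple(wide_cfg, True, "tenant_group"))  # True
print(simple(wide_cfg, True, "tenant"))        # False
```

The last line shows why locking the feature off at the tenant does not work: the lock also cuts off the group's value.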

### When someone belongs to more than one group

Only one group's settings apply to any given person. When someone is a member of more than one group, the settings from their highest-priority group that has any configuration are used, and the other groups are ignored for that person. A group has configuration for a person once any setting is set or locked for it, either as a tenant-wide group setting or as an organization group setting in that person's organization.

When a higher-priority group gains configuration for someone, it replaces the lower-priority group that applied to them before. The lower-priority group's settings, including locked ones, stop applying to them. Removing a group's last setting, changing the priority order, or changing someone's group memberships in your identity provider can also change which group applies to a person.
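
The selection rule amounts to taking the first match in priority order. A minimal sketch, assuming tenant-wide group settings are keyed by group and organization group settings by organization and group. The function, group names, organization names, and setting names are hypothetical.

```python
# Hypothetical model of choosing the one group whose settings apply.
def applicable_group(priority, memberships, org, tenant_cfg, org_cfg):
    """Return the highest-priority group with configuration for this person."""
    for group in priority:  # Highest priority first.
        if group not in memberships:
            continue
        # Either scope counts, but only for the person's own organization.
        if tenant_cfg.get(group) or org_cfg.get((org, group)):
            return group
    return None  # No group settings apply.


priority = ["reviewers", "analysts"]
member_of = {"reviewers", "analysts"}
tenant_cfg = {"analysts": {"feature_x": True}}
org_cfg = {("org-a", "reviewers"): {"feature_y": False}}

print(applicable_group(priority, member_of, "org-a", tenant_cfg, org_cfg))  # reviewers
print(applicable_group(priority, member_of, "org-b", tenant_cfg, org_cfg))  # analysts
```

In `org-a`, a single unrelated setting on `reviewers` is enough to displace everything set for `analysts`.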

A tenant administrator sets the priority order on the [Identity and access](/docs/government/tenant-admin/identity-and-access#directory-groups) page. The order cannot be changed at the organization level.

## What differs between the tenant and organization levels

Almost all settings can be set at either level, with these differences:

* **Some settings can be set only by a tenant administrator.** [Let organizations manage their own seat tiers](/docs/government/config/settings#let-organizations-manage-their-own-seat-tiers) and [Compliance API](/docs/government/config/settings#compliance-api) appear on both pages, but are always read-only at the organization level.
* **Tenant administrators can open any organization's Config page** and act on that organization's behalf, as described under [Config at the tenant level](/docs/government/tenant-admin/configuration). Organization owners see only [their own organization](/docs/government/org-admin/configuration).
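
These differences, together with the settings that can't be set for a group, can be summarized as one check. A minimal sketch that ignores locks, lists only the settings named on this page, and leaves out the case of a tenant administrator editing an organization's group settings. The `can_set` function, role names, and level keys are hypothetical.

```python
# Hypothetical check of who can set what, and where. Locks are not modeled.
TENANT_ONLY = {
    "Let organizations manage their own seat tiers",
    "Compliance API",
}
NOT_FOR_GROUPS = {
    "Organization instructions",
    "Organization Analytics connector",
    "Analytics API",
    "Tenant usage keys",
}


def can_set(role, level, setting, own_org=None, target_org=None):
    if setting in TENANT_ONLY and level != "tenant":
        return False  # Read-only everywhere except the tenant level.
    if setting in NOT_FOR_GROUPS and level.endswith("_group"):
        return False
    if role == "tenant_admin":
        # Organization group settings are not modeled for this role.
        return None if level == "org_group" else True
    # Organization owners work only within their own organization.
    return level in ("organization", "org_group") and target_org == own_org


print(can_set("tenant_admin", "tenant", "Compliance API"))              # True
print(can_set("tenant_admin", "organization", "Compliance API"))        # False
print(can_set("org_owner", "organization", "Analytics API", "a", "a"))  # True
print(can_set("org_owner", "org_group", "Analytics API", "a", "a"))     # False
print(can_set("org_owner", "organization", "Analytics API", "a", "b"))  # False
```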

## When changes take effect

Settings that govern the admin portal apply immediately. Settings that govern the Claude applications themselves are delivered to each member's application the next time it [refreshes its configuration](/docs/government/deploy-desktop/configure#things-to-know). You do not need to push anything.

Most changes take effect when the member restarts the application. Claude Desktop prompts for that restart, and requires it once the [Restart deadline for configuration changes](/docs/government/config/settings#restart-deadline-for-configuration-changes) has passed. On Claude Desktop 2.2553.0 and later, a few settings, such as the **Claude Desktop banner**, take effect in a running application without a restart. The Claude Code command-line tool applies its settings [at startup and on an hourly poll](https://code.claude.com/docs/en/claude-apps-gateway#whats-enforced-on-developers).
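
What a Claude Desktop member sees after a configuration refresh can be sketched as follows. The function, its result strings, and the older version number are hypothetical, and the set of settings that apply without a restart holds only the one example named on this page.

```python
# Hypothetical model of what follows a configuration refresh in Claude Desktop.
LIVE_SINCE = (2, 2553, 0)
LIVE_SETTINGS = {"Claude Desktop banner"}  # Not a complete list.


def desktop_outcome(version, setting, deadline_passed):
    # Compare numerically: as text, "2.999.0" would sort after "2.2553.0".
    parsed = tuple(int(part) for part in version.split("."))
    if parsed >= LIVE_SINCE and setting in LIVE_SETTINGS:
        return "applies without restart"
    return "restart required" if deadline_passed else "restart prompted"


banner = "Claude Desktop banner"
print(desktop_outcome("2.2553.0", banner, False))  # applies without restart
print(desktop_outcome("2.999.0", banner, False))   # restart prompted
print(desktop_outcome("2.999.0", banner, True))    # restart required
```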

Changes to the session limits reach members as follows:

* **Session idle timeout**: A shorter timeout applies to new sign-ins immediately. Members who are already signed in move to it within the timeout period their session already had.
* **Maximum session length**: Raising or removing the maximum applies to new sign-ins only. Lowering it, or setting one for the first time, also reaches members who are already signed in, and takes up to one idle timeout period to do so.
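
These rules give a worst-case delay for members who are already signed in. A minimal sketch, assuming all values are in minutes. The function names and sample durations are hypothetical, and a longer idle timeout is left out because this page doesn't describe that case.

```python
# Hypothetical worst-case delays, in minutes, for sessions already signed in.
def idle_timeout_delay(old, new):
    """Longest wait before a shorter idle timeout reaches an existing session."""
    if new >= old:
        raise ValueError("only a shorter timeout is modeled")
    return old  # The period the session already had.


def max_length_delay(old, new, idle_timeout):
    """Longest wait for a maximum length change.

    For old and new, None means no maximum. A result of None means the
    change applies to new sign-ins only.
    """
    tightened = new is not None and (old is None or new < old)
    return idle_timeout if tightened else None


print(idle_timeout_delay(30, 15))       # 30
print(max_length_delay(480, 240, 30))   # 30 (lowered)
print(max_length_delay(None, 240, 30))  # 30 (set for the first time)
print(max_length_delay(240, 480, 30))   # None (raised)
print(max_length_delay(240, None, 30))  # None (removed)
```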

## Working with the list

To remove your value and return to whatever the level above provides, expand the setting, select **Reset to default**, and save. Values set at other levels are unaffected and remain in effect once yours is gone.
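
A reset removes one level's entry and leaves the rest of the chain alone. A minimal sketch, assuming a simple-value setting with no locks. The function names, level keys, and values are hypothetical.

```python
# Hypothetical model of resetting one level of a simple-value setting.
CHAIN = ["anthropic", "tenant", "tenant_group", "organization", "org_group"]


def resolve(values):
    return [values[level] for level in CHAIN if level in values][-1]


def reset(values, level):
    """Return a copy without the given level's value."""
    return {key: value for key, value in values.items() if key != level}


values = {"anthropic": "D", "tenant": "T", "organization": "O"}

print(resolve(reset(values, "organization")))  # T
print(resolve(reset(values, "tenant")))        # O
```

Resetting at the organization falls back to the tenant's value, not to the Anthropic default. Resetting at the tenant leaves the organization's own value in effect.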

### Previewing impact

On the tenant Config page, change a setting and select **Preview impact** before you save to see what each organization has now and what it would get. Preview isn't available for settings whose values are hidden for security reasons (for example, settings that can contain authorization tokens).
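
A preview is useful because one tenant change can affect organizations differently. A minimal sketch of the before-and-after comparison, assuming a restriction measured in minutes where smaller is tighter, with no locks or groups. The functions, organization names, and values are hypothetical.

```python
# Hypothetical before-and-after comparison for a tenant-level restriction.
def effective(tenant_value, org_value):
    # None means the organization has not set its own value.
    return tenant_value if org_value is None else min(tenant_value, org_value)


def preview(current, proposed, org_values, hidden=False):
    """Map each organization to (what it has now, what it would get)."""
    if hidden:
        raise ValueError("no preview for settings with hidden values")
    return {
        org: (effective(current, value), effective(proposed, value))
        for org, value in org_values.items()
    }


orgs = {"org-a": 15, "org-b": None, "org-c": 45}
print(preview(60, 30, orgs))
# {'org-a': (15, 15), 'org-b': (60, 30), 'org-c': (45, 30)}
```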

### Comparing settings across levels

On the Config page, select **Compare config across levels** to see every setting side by side across the full chain.

Type a name into the search box above the table to see which settings apply to that person. Select a row to see how its final value was reached.
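
Working out how a final value was reached means noting what happened at each level. A minimal sketch for a restriction, assuming smaller is tighter and starting at the tenant so the Anthropic default is left out. The `trace` function, its notes, and the values are hypothetical and don't mirror the wording on the page.

```python
# Hypothetical step-by-step trace of a restriction, starting at the tenant.
CHAIN = ["tenant", "tenant_group", "organization", "org_group"]


def trace(values, locked_at=None):
    """Return one (level, value, note) row per level, plus the final value."""
    rows, current, locked = [], None, False
    for level in CHAIN:
        value = values.get(level)
        if value is None:
            note = "not set"
        elif locked:
            note = "ignored: below lock"
        elif current is None or value < current:
            current, note = value, "applied"
        else:
            note = "ignored: not tighter"
        rows.append((level, value, note))
        locked = locked or level == locked_at  # Affects only later levels.
    return rows, current


values = {"tenant": 30, "organization": 60, "org_group": 15}
rows, final = trace(values)
for row in rows:
    print(row)
print(final)                       # 15
print(trace(values, "tenant")[1])  # 30
```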