# Manage plugins and connectors
Source: https://claude.com/docs/government/config/plugins-and-connectors

Upload plugins and skills in Claude for Government: archive rules, size limits, the Runs code marker, install behavior, updates, and removal.

> **Who this is for:** Tenant administrators and organization owners who deliver plugins and connectors to the members they manage.

You add plugins and skills on the **Plugins** card and connectors on the **Connectors** card, under **Settings > Config** in the admin portal. The cards themselves are listed under [Integrations](/docs/government/config/settings#integrations) in Available settings.

## Plugins versus connectors

A connector gives Claude access to another service, such as a search tool your agency runs. To add a connector, see [Connectors](/docs/government/connectors/overview). For what a connector's tool policy means for members, see [Tool policy](/docs/government/connectors/overview#tool-policy).

A plugin is a package that changes how Claude works. It can add skills, slash commands, and sub-agents. It can also carry [hooks](https://code.claude.com/docs/en/hooks): actions the plugin author sets to run automatically at defined points during a session, such as a command that runs when a session starts. Hooks run on the member's machine. A plugin can also declare its own MCP servers, and [Plugins that run code](#plugins-that-run-code) describes how they behave.
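
As a rough illustration of a hook that runs when a session starts, this sketch produces the JSON text for a hooks file. The `SessionStart` event name, the nesting, and the `hooks/hooks.json` file name are assumptions taken from the general Claude Code hooks format rather than from this page, and the `echo` command is a placeholder. Check the hooks reference before you rely on the layout.

```python
import json

# Assumed layout (general Claude Code hooks format):
# event name -> list of groups -> list of hook actions.
hooks_config = {
    "hooks": {
        "SessionStart": [
            {
                "hooks": [
                    # Placeholder command; it would run on the member's machine.
                    {"type": "command", "command": "echo 'Session started'"}
                ]
            }
        ]
    }
}

# Text to save in the plugin, assumed to go in hooks/hooks.json.
hooks_json = json.dumps(hooks_config, indent=2)
print(hooks_json)
```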

## Plugin archive formats

On the **Config** page, open the **Plugins** card, click **Add plugins**, and drop the file. The preview shows the plugin's name, version, description, and any [**Runs code**](#plugins-that-run-code) marker. For a skill or a single plugin package, choose its [install behavior](#install-behavior) and click **Add plugin**. Plugins you add are saved immediately.

The **Plugins** card accepts a single `.zip` or `.skill` file. The file can be [one skill](#distribute-skills), one plugin package, or a marketplace archive that holds several plugins, such as the downloaded ZIP of a repository that publishes a set of plugins. A skill or a single plugin package can be up to 10 MB, and a marketplace archive can be up to 15 MB. A plugin package can hold up to 50 MB of uncompressed content, whether you upload it on its own or inside a marketplace archive.
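
A small file can still exceed the uncompressed limit, so it helps to check both sizes before you upload. This is a minimal sketch, assuming 1 MB means 1,000,000 bytes (the stricter reading). The function name and the `plugin_dirs` parameter are hypothetical.

```python
import io
import zipfile

MB = 1_000_000  # Assumption: decimal megabytes, the stricter reading.
PACKAGE_LIMIT = 10 * MB       # One skill or one plugin package.
MARKETPLACE_LIMIT = 15 * MB   # A marketplace archive.
UNCOMPRESSED_LIMIT = 50 * MB  # Uncompressed content per plugin package.


def size_problems(archive, marketplace=False, plugin_dirs=("",)):
    """Hypothetical helper: return the size limits the zip bytes exceed.

    plugin_dirs holds one path prefix per plugin; the default empty
    prefix treats the whole archive as a single plugin.
    """
    problems = []
    limit = MARKETPLACE_LIMIT if marketplace else PACKAGE_LIMIT
    if len(archive) > limit:
        problems.append(f"file is larger than {limit // MB} MB")
    with zipfile.ZipFile(io.BytesIO(archive)) as zf:
        entries = zf.infolist()
    for prefix in plugin_dirs:
        # file_size is the uncompressed size recorded for each entry.
        total = sum(e.file_size for e in entries if e.filename.startswith(prefix))
        if total > UNCOMPRESSED_LIMIT:
            problems.append(f"{prefix or 'package'} exceeds 50 MB uncompressed")
    return problems
```

For a marketplace archive, pass `marketplace=True` and one prefix per plugin subdirectory, each ending in `/`, because the 50 MB limit applies to each plugin package separately.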

From a marketplace archive, you select which plugins to add, subject to these rules:

* **Plugins hosted elsewhere**: Only plugins whose files are packaged inside the archive are added, so an entry in the marketplace listing that points to a plugin hosted elsewhere is skipped.
* **Layout**: Each plugin sits in its own subdirectory, and the marketplace listing points at those subdirectories. A listing entry whose source is the archive root itself, `./`, is not supported and adds nothing. If a repository is laid out as a single plugin with its own marketplace file, remove the marketplace file and upload the repository as one plugin.
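
These two rules can be sketched as a filter over the listing, which helps you predict which entries an upload skips. The sketch assumes the general Claude Code marketplace shape (a `plugins` array whose `source` is either a `./` relative path or an object for a remote host) and paths relative to the marketplace root. The function and the plugin names are hypothetical.

```python
def split_entries(listing, paths):
    """Hypothetical helper: return (packaged, skipped) plugin names."""
    packaged, skipped = [], []
    for entry in listing.get("plugins", []):
        source = entry.get("source")
        # Assumption: anything other than a "./" path is hosted elsewhere.
        if not isinstance(source, str) or not source.startswith("./"):
            skipped.append(entry["name"])
            continue
        subdir = source[2:].strip("/")
        # An empty subdirectory means the archive root, which is unsupported.
        # Otherwise the plugin's manifest must be inside the archive.
        if subdir and f"{subdir}/.claude-plugin/plugin.json" in paths:
            packaged.append(entry["name"])
        else:
            skipped.append(entry["name"])
    return packaged, skipped


# Hypothetical listing and archive contents.
listing = {
    "plugins": [
        {"name": "writing", "source": "./plugins/writing"},
        {"name": "remote", "source": {"source": "github", "repo": "acme/remote"}},
        {"name": "root", "source": "./"},
    ]
}
paths = {"plugins/writing/.claude-plugin/plugin.json"}
print(split_entries(listing, paths))  # (['writing'], ['remote', 'root'])
```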

### What a plugin archive can contain

A plugin package is laid out around a manifest at `.claude-plugin/plugin.json`. The [plugins reference](https://code.claude.com/docs/en/plugins-reference) describes the general plugin format. Claude for Government accepts the narrower set described here, so a package that follows only the general reference can be rejected.

* **Manifest**: The manifest is a JSON object, saved as UTF-8 without a byte-order mark. `name` and `version` are required. `name` becomes the plugin's identity everywhere it appears. It can use only lowercase letters, digits, hyphens, and underscores, must start with a letter or digit, and can be up to 64 characters long. Add a short `description`.
* **Folders**: Content sits in a fixed set of folders, all lowercase and case-sensitive: `skills/`, `commands/`, `agents/`, `hooks/`, and `monitors/`, plus `.claude-plugin/` for the manifest and an optional `icon.png`. `commands/` and `agents/` take `.md` files, `hooks/` and `monitors/` take `.json` files, and `skills/` takes text files in these formats: `.md`, `.txt`, `.json`, `.yaml`, `.yml`, `.csv`.
* **Other files**: The root can also hold files such as `README.md`, `LICENSE`, and `CONNECTORS.md`. Other text files in those formats, at the root or in folders of your own, are accepted. Any other file type, anywhere in the package, is rejected.
* **Text only**: Apart from the optional icon, everything in a package must be text in UTF-8.
* **Names**: File and folder names must be ASCII. No name may start with a dot, apart from `.claude-plugin/` and a root `.mcp.json`. Leave out repository files such as `.github/` or `.gitattributes`. The upload drops `.gitignore`, `.DS_Store`, and Apple's `__MACOSX/` folders for you.
* **Zip paths**: Paths inside the zip must use forward slashes. File Explorer's **Compress to ZIP file** writes them, while Windows PowerShell 5.1's `Compress-Archive` can write backslash paths, which the upload rejects. The zip can wrap everything in one top folder, as it does when you zip the plugin folder or download a repository as a ZIP, as long as the plugin holds no dot-prefixed files beyond those allowed under **Names**.
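
The manifest and path rules above can be approximated as a pre-upload check. This sketch is not the portal's validator. It assumes paths are relative to the plugin root (any wrapping top folder removed), that the icon sits at `.claude-plugin/icon.png`, and that `LICENSE` is the only root file without an extension. The function names are hypothetical.

```python
import json
import re
from pathlib import PurePosixPath

NAME_RE = re.compile(r"[a-z0-9][a-z0-9_-]{0,63}")
TEXT_EXTS = {".md", ".txt", ".json", ".yaml", ".yml", ".csv"}
FOLDER_EXTS = {
    "commands": {".md"},
    "agents": {".md"},
    "hooks": {".json"},
    "monitors": {".json"},
}
DROPPED = {".gitignore", ".DS_Store", "__MACOSX"}
# Assumption: icon location and the extensionless LICENSE file.
ALWAYS_OK = {".mcp.json", ".claude-plugin/icon.png", "LICENSE"}


def manifest_problems(raw):
    """Hypothetical helper: check the bytes of plugin.json."""
    if raw.startswith(b"\xef\xbb\xbf"):
        return ["has a byte-order mark"]
    try:
        manifest = json.loads(raw.decode("utf-8"))
    except ValueError:  # Covers both bad UTF-8 and bad JSON.
        return ["is not valid UTF-8 JSON"]
    if not isinstance(manifest, dict):
        return ["is not a JSON object"]
    problems = [f"missing {key}" for key in ("name", "version") if key not in manifest]
    name = manifest.get("name")
    if "name" in manifest and not (isinstance(name, str) and NAME_RE.fullmatch(name)):
        problems.append("invalid name")
    return problems


def path_problem(path):
    """Hypothetical helper: return why a path is rejected, or None."""
    if "\\" in path:
        return "backslash in path"
    if not path.isascii():
        return "non-ASCII name"
    parts = path.rstrip("/").split("/")
    if path in ALWAYS_OK or DROPPED.intersection(parts):
        return None
    # Only a top-level .claude-plugin folder may start with a dot.
    rest = parts[1:] if parts[0] == ".claude-plugin" else parts
    if any(part.startswith(".") for part in rest):
        return "dot-prefixed name"
    if path.endswith("/"):
        return None  # Directory entries have no file type to check.
    allowed = FOLDER_EXTS.get(parts[0], TEXT_EXTS) if len(parts) > 1 else TEXT_EXTS
    if PurePosixPath(path).suffix not in allowed:
        return "file type not accepted here"
    return None


print(path_problem("skills/brand-guidelines/build.py"))  # file type not accepted here
print(path_problem(".github/workflows/ci.yml"))  # dot-prefixed name
```

On Windows, Python's `zipfile` turns backslashes into forward slashes in the names it reports, so the backslash check can miss a bad archive there.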

### Distribute skills

To distribute one skill, go to **Settings > Config**, open the **Plugins** card, click **Add plugins**, and drop the skill's `.skill` file or a zip of its folder. In the preview, choose an [install behavior](#install-behavior) and click **Add plugin**. Claude for Government adds the skill as a plugin with the `name` from its `SKILL.md`.

When you add a skill on its own, the upload rejects content such as the following, and the **Add plugins** dialog says what to change:

* Files outside a plugin package's [accepted text formats](#what-a-plugin-archive-can-contain), such as `.py` or `.sh` scripts
* [Frontmatter fields](https://code.claude.com/docs/en/skills#frontmatter-reference) such as `hooks` and `allowed-tools`
* [`!` commands](https://code.claude.com/docs/en/skills#inject-dynamic-context) in `SKILL.md`
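
To catch these before you upload, a scan along the following lines may help. It covers only the examples listed above, so the upload can reject more. It assumes a `!` command is written as `!` followed by a backtick-quoted command and that frontmatter keys are unindented lines between two `---` lines. The function name and sample skill are hypothetical.

```python
import re
from pathlib import PurePosixPath

TEXT_EXTS = {".md", ".txt", ".json", ".yaml", ".yml", ".csv"}
BLOCKED_FIELDS = {"hooks", "allowed-tools"}  # The examples named above only.
BANG_COMMAND = re.compile(r"!`[^`]+`")  # Assumed syntax for ! commands.


def skill_problems(files):
    """Hypothetical helper: files maps skill-relative paths to text."""
    problems = [
        f"{path}: file type not accepted"
        for path in files
        if PurePosixPath(path).suffix not in TEXT_EXTS
    ]
    text = files.get("SKILL.md", "")
    lines = text.splitlines()
    if lines and lines[0] == "---" and "---" in lines[1:]:
        for line in lines[1:lines.index("---", 1)]:
            # Indented lines keep their leading spaces, so only top-level keys match.
            key = line.split(":", 1)[0]
            if key in BLOCKED_FIELDS:
                problems.append(f"SKILL.md: frontmatter field {key}")
    if BANG_COMMAND.search(text):
        problems.append("SKILL.md: ! command")
    return problems


# Hypothetical skill that breaks all three rules.
skill = {
    "SKILL.md": "---\nname: demo\nallowed-tools: Read\n---\nToday: !`date`\n",
    "setup.sh": "echo hi\n",
}
for problem in skill_problems(skill):
    print(problem)
```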

To change a `.skill` file, unzip it, edit the files, and zip the folder that holds `SKILL.md`.
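
The unzip and rezip steps might look like this sketch, which assumes the `.skill` file holds one folder with `SKILL.md` inside it. Both function names are hypothetical.

```python
import zipfile
from pathlib import Path


def unpack_skill(skill_file, workdir):
    """Hypothetical helper: unzip and return the folder that holds SKILL.md."""
    with zipfile.ZipFile(skill_file) as zf:
        zf.extractall(workdir)
    # Assumption: the archive contains exactly one SKILL.md.
    return next(Path(workdir).rglob("SKILL.md")).parent


def zip_skill(folder, out_file):
    """Hypothetical helper: zip the skill folder, keeping it as the top folder."""
    folder = Path(folder)
    with zipfile.ZipFile(out_file, "w", zipfile.ZIP_DEFLATED) as zf:
        for path in sorted(folder.rglob("*")):
            if path.is_file():
                # as_posix() writes forward slashes on every platform.
                zf.write(path, path.relative_to(folder.parent).as_posix())
```

Call `unpack_skill`, edit the files in the folder it returns, then call `zip_skill` with an output path outside that folder so the new zip does not include itself.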

For a plugin package, the upload checks packaging, not skill content. Read each skill before you add it, whether you add it on its own or in a plugin.

To distribute several skills together, bundle them in a plugin. The smallest valid package is the manifest plus your skill folder under `skills/`:

```text theme={null}
acme-skills.zip
├── .claude-plugin/
│   └── plugin.json
└── skills/
    └── brand-guidelines/
        ├── SKILL.md
        └── palette.csv
```

Here `plugin.json` can be `{"name": "acme-skills", "version": "1.0.0", "description": "Agency writing skills"}`. Inside `skills/`, each skill is one folder holding a `SKILL.md` whose frontmatter carries a `description` and a `name` that matches the folder name, with any reference files beside it. The [skill authoring guide](/docs/skills/how-to) covers the format, but an upload that contains the scripts or binary assets it describes is rejected. [What a plugin archive can contain](#what-a-plugin-archive-can-contain) has the full rules.
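
One way to build the `acme-skills.zip` layout above is sketched here. The manifest values and paths come from this page, while the function name, the skill's description and body, and the palette row are placeholders.

```python
import io
import json
import zipfile


def build_package():
    """Hypothetical helper: return the bytes of a minimal plugin package."""
    manifest = {
        "name": "acme-skills",
        "version": "1.0.0",
        "description": "Agency writing skills",
    }
    skill = "brand-guidelines"
    # The frontmatter name matches the folder name; the other text is placeholder.
    skill_md = (
        f"---\nname: {skill}\n"
        "description: Apply agency brand colors to documents\n---\n\n"
        "Use the colors listed in palette.csv.\n"
    )
    files = {
        ".claude-plugin/plugin.json": json.dumps(manifest, indent=2),
        f"skills/{skill}/SKILL.md": skill_md,
        f"skills/{skill}/palette.csv": "name,hex\nprimary,#000000\n",  # Placeholder.
    }
    buffer = io.BytesIO()
    with zipfile.ZipFile(buffer, "w", zipfile.ZIP_DEFLATED) as zf:
        for path, text in files.items():
            # "utf-8" (not "utf-8-sig") writes no byte-order mark.
            zf.writestr(path, text.encode("utf-8"))
    return buffer.getvalue()
```

Save the returned bytes as `acme-skills.zip` and drop that file in the **Add plugins** dialog.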

After [adding a skill or plugin](#plugin-archive-formats), open Claude Desktop as a member. If you chose [**Members choose**](#install-behavior), install the plugin that holds the skill. Then give Claude a task that the skill should match, and confirm that Claude uses the skill.

## Plugins that run code

A **Runs code** marker in the upload preview warns that the plugin can run code on the member's machine, for example through hooks or an MCP server. You confirm that you trust a marked package before it is added, and for a marketplace archive one confirmation covers every marked plugin in the batch. After you add it, the plugin's row on the **Plugins** card keeps the marker. You are responsible for the plugins you distribute to members, so read each plugin's contents before you upload it, marked or not.
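
To decide what to read first, you can list the parts of a package most likely to run code. This sketch is a review aid and not the logic behind the marker. Including `monitors/` and the inline `hooks` and `mcpServers` manifest fields is an assumption based on the general plugin format, and the function name is hypothetical.

```python
import io
import json
import zipfile

MANIFEST = ".claude-plugin/plugin.json"


def review_first(archive):
    """Hypothetical helper: list entries that may run code.

    Assumes the zip has no wrapping top folder.
    """
    with zipfile.ZipFile(io.BytesIO(archive)) as zf:
        names = zf.namelist()
        manifest = json.loads(zf.read(MANIFEST))
    # Assumption: these files can define commands or MCP servers.
    found = [
        name
        for name in names
        if name == ".mcp.json"
        or (name.startswith(("hooks/", "monitors/")) and not name.endswith("/"))
    ]
    # Assumption: the manifest can also declare these fields directly.
    found += [f"{MANIFEST}: {key}" for key in ("hooks", "mcpServers") if key in manifest]
    return found
```

An empty result does not show that a package is safe, so read the skills, commands, and agents as well.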

When a plugin declares an MCP server, Claude Desktop can run a local server on the member's machine or connect to a remote one. If the server does not start or connect, check [**Let members add their own connectors**](/docs/government/config/settings#let-members-add-their-own-connectors), [**Member-added connectors**](/docs/government/config/settings#member-added-connectors), and [**Blocked connectors**](/docs/government/config/settings#blocked-connectors).

## Install behavior

Each plugin on the **Plugins** card has an install behavior. To change it, set it on the plugin's row and save the change. **Auto-install** installs the plugin on every member's Claude Desktop without the member doing anything. **Members choose** offers the plugin to members, who install it themselves from their organization's plugins in Claude Desktop, as described in [Plugins in Claude Desktop](/docs/government/desktop/plugins). Plugins you add from a marketplace archive start as **Members choose**.

Claude Desktop syncs your organization's plugin list when it starts and periodically while it runs, so you do not need to push anything. A member can remove a plugin you installed automatically, and it stays removed on the device where they removed it.
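
The effect of a sync on one device can be modeled roughly as follows. This is a simplified model of the behavior described on this page, including removal as covered in [Update or remove a plugin](#update-or-remove-a-plugin), and not Claude Desktop's implementation. The function, the behavior strings, and the plugin names are hypothetical.

```python
def after_sync(delivered, installed, removed_here):
    """Hypothetical model: delivered plugins present on one device after a sync.

    delivered maps plugin names to "auto" or "choose" (made-up labels).
    """
    # Plugins that are no longer delivered drop off the device.
    kept = {name for name in installed if name in delivered}
    # Auto-install skips plugins the member removed on this device.
    auto = {
        name
        for name, behavior in delivered.items()
        if behavior == "auto" and name not in removed_here
    }
    return kept | auto


delivered = {"writing": "auto", "review": "auto", "extras": "choose"}
result = after_sync(delivered, installed={"retired"}, removed_here={"review"})
print(sorted(result))  # ['writing']
```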

**Let members add plugin marketplaces** and **Let members add their own plugins** control whether members can also add plugins of their own, as described under [Integrations](/docs/government/config/settings#member-added-plugins-and-marketplaces) in Available settings. Both are off by default. Plugins that members add are separate from the ones you add and do not appear on the **Plugins** card.

## Where plugins are added

Plugins are added at the tenant or organization level. Plugins the tenant adds flow to every organization and appear on each organization's **Plugins** card under **From levels above**. A plugin an organization adds with the same name takes priority over the tenant's for that organization's members.
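
In effect, the list an organization's members receive behaves like a merge keyed on plugin name, as in this sketch. The function, plugin names, and versions are hypothetical.

```python
def effective_plugins(tenant, organization):
    """Hypothetical model: merge plugin lists keyed by name."""
    # Later entries win, so the organization's plugin overrides the tenant's.
    return {**tenant, **organization}


tenant = {"acme-skills": "1.0.0", "records": "2.1.0"}
organization = {"acme-skills": "1.0.0-org"}
print(effective_plugins(tenant, organization))
# {'acme-skills': '1.0.0-org', 'records': '2.1.0'}
```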

A tenant administrator can lock the plugin list under **Advanced: raw configuration** on the card. A locked list is read-only for organizations and follows the lock behavior in [How Config works](/docs/government/config/overview#locks).

## Update or remove a plugin

A plugin stays at the version you last uploaded.

To update a plugin, go to **Settings > Config**, open the **Plugins** card, click **Add plugins**, and upload the new version's archive. An archive whose manifest `name` matches a plugin you already added replaces that plugin regardless of either `version` value, and members who have the plugin receive the new version automatically. Give each upload a new `version` so that older Claude Desktop versions pick it up.

To refresh the plugins you added from a marketplace archive, upload a new version of the archive with the same **Tag**, which the preview fills in from the marketplace's name. Plugins under that tag that are missing from the new archive are removed unless you choose in the preview to keep them.
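
To anticipate what a marketplace refresh changes, you can compare names as in this sketch. It assumes that you select every plugin in the new archive. The function, the `keep_missing` parameter, and the sample names are hypothetical.

```python
def plan_refresh(current, tag, new_names, keep_missing=False):
    """Hypothetical model: current maps plugin names to their tag, or None."""
    existing = set(current)
    incoming = set(new_names)
    tagged = {name for name, plugin_tag in current.items() if plugin_tag == tag}
    return {
        # A name match replaces a plugin you already added.
        "replace": sorted(incoming & existing),
        "add": sorted(incoming - existing),
        # Only plugins under the same tag are candidates for removal.
        "remove": [] if keep_missing else sorted(tagged - incoming),
    }


current = {"writing": "acme", "old-helper": "acme", "standalone": None}
plan = plan_refresh(current, "acme", ["writing", "new-helper"])
print(plan)
# {'replace': ['writing'], 'add': ['new-helper'], 'remove': ['old-helper']}
```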

To update a skill that you added on its own, [upload the changed file](#distribute-skills) with the same `name` in `SKILL.md`. The upload replaces the plugin that holds the skill and sets a new version for you.

To remove a plugin, click its remove icon and save the change. Claude for Government stops delivering the plugin, and Claude Desktop removes it for members who have it the next time it [syncs your organization's plugin list](#install-behavior). After that sync, a new chat, task, or Code session cannot use the plugin. To stop the plugin in a chat, task, or Code session that is already open, have the member fully quit and reopen Claude Desktop. Claude Desktop versions earlier than 1.46388.1 keep the plugin, hooks included, until the member removes it.
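
If you keep an inventory of installed versions, a check like this sketch can flag devices where the member must remove the plugin by hand. It assumes versions are dot-separated integers, and the function name and sample versions are hypothetical.

```python
CUTOFF = (1, 46388, 1)


def needs_manual_removal(version):
    """Hypothetical helper: True for versions earlier than 1.46388.1."""
    # Assumption: every part is an integer. Compare numerically, because a
    # string comparison would order "1.9999.0" after "1.46388.1".
    return tuple(int(part) for part in version.split(".")) < CUTOFF


print(needs_manual_removal("1.9999.0"))   # True
print(needs_manual_removal("1.46388.1"))  # False
```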