# Available settings
Source: https://claude.com/docs/government/config/settings

This page lists the Config page settings in Claude for Government, such as session timeouts, network and folder access, tool approvals, connectors, plugins, telemetry, and updates.

> **Who this is for:** Tenant administrators and organization owners who set product behavior for the people they manage.

Each setting appears on the **Config** page in the admin portal, under its category in the page's sidebar. Unless noted otherwise, a setting can be set at both the tenant and organization levels. To set a value for a directory group, see [Group-specific settings](/docs/government/config/overview#group-specific-settings). For how the levels combine, what locking does, when a change reaches members, and how to compare and preview values, see [How Config works](/docs/government/config/overview).

Where **Applies to** gives a version, earlier versions ignore the setting. The **Config** page can show settings that are not listed here.
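
To check a fleet inventory against these minimums, compare versions part by part as numbers. This is a minimal sketch, assuming versions are plain dotted numbers like the ones on this page. The function names are hypothetical and are not part of any Claude product.

```python
from typing import Optional, Tuple


def parse_version(text: str) -> Tuple[int, ...]:
    """Hypothetical helper: split "1.52386.0" into (1, 52386, 0)."""
    # Assumption: every part is a number, with no suffix such as "-beta".
    return tuple(int(part) for part in text.split("."))


def setting_applies(installed: str, minimum: Optional[str]) -> bool:
    """Hypothetical helper: True if the installed version honors the setting."""
    if minimum is None:
        return True  # No version listed under "Applies to".
    return parse_version(installed) >= parse_version(minimum)


print(setting_applies("6.6395.0", "19.9903.0"))   # False
print(setting_applies("19.9903.0", "6.6395.0"))   # True
```

Comparing the versions as text would give the wrong answer here, because `"6.6395.0"` sorts after `"19.9903.0"`.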

## Product availability

| Setting | What it does | Default | Applies to |
| - | - | - | - |
| **Claude Desktop** | Makes Claude Desktop available. | On | Claude Desktop |
| **Claude Desktop home** | Chooses what members see in Claude Desktop: **Standard** (Chat and Cowork combined), **Simple** (Chat), **Chat only** (Chat without Advanced file analysis), or **Off** (Code only). **Separate settings** leaves the choice to the Chat, file analysis, and Cowork switches. Any other option your agency chooses overrides those switches, unless a level above has locked one of them. | Set by Anthropic | Claude Desktop 1.52386.0 or later |
| **Chat in Claude Desktop** | Lets members chat with Claude in Claude Desktop, for quick questions and drafting. Without Chat, members cannot open their existing chats. [One exception applies](#members-with-cowork). | On | Claude Desktop |
| **Advanced file analysis in Chat** | Lets Claude run code in a sandbox for data analysis in Chat. Only takes effect where **Shell commands** and **Chat in Claude Desktop** are both on. Without this setting, Claude cannot read Word, Excel, or PowerPoint files that members attach in Chat or keep in a skill. [One exception applies](#members-with-cowork). | On | Claude Desktop |
| **Cowork in Claude Desktop** | Lets members give Claude longer tasks, such as research, analysis, and drafting documents, which it works through on its own in Claude Desktop. Without Cowork, members cannot continue their Cowork tasks. Claude Desktop versions earlier than 1.30096.1 can still show Cowork while it is off, but do not run its tasks. | On | Claude Desktop |
| **Code in Claude Desktop** | Lets members use Claude Code inside Claude Desktop to write and run code. Without Code, members cannot continue their existing Code sessions. | On | Claude Desktop |
| **Scheduled tasks** | Lets members set up [tasks that Claude runs on a schedule](/docs/third-party/claude-desktop/configuration#scheduledtasksenabled). Turning it off also turns off scheduling in Claude Code, such as `/loop`. | On | Claude Desktop 2.110.0 or later, Claude Code |
| **Artifact types > Design** (beta) | Lets members ask Claude for [a design](/docs/government/desktop/design-and-slides), such as a mockup, poster, or web page, and edit it with Claude. While it is off, members cannot start new designs. Turning it off does not delete the designs they have. | Off | Claude Desktop 6.6395.0 or later |
| **Artifact types > Slides** (beta) | Lets members ask Claude for [a slide deck](/docs/government/desktop/design-and-slides) and edit it with Claude. While it is off, members cannot start new decks. Turning it off does not delete the decks they have. | Off | Claude Desktop 6.6395.0 or later |
| **Export and import between computers** | Lets members [export their Claude Desktop data to a zip file and import it on another computer](/docs/government/desktop/import#move-your-data-to-another-computer). The zip file [isn't encrypted](/docs/government/security/security-and-data-handling#can-users-export-their-data-to-another-device). | Off | Claude Desktop 6.6395.0 or later |
| **Inline visualizations** | Lets Claude draw interactive charts, diagrams, and question forms in its replies, without asking first. The drawings run on the member's computer, can include links, and have no network access by default. At most, they can reach [cdnjs, jsDelivr, unpkg, esm.sh, and Google Fonts](/docs/third-party/claude-desktop/telemetry#drawings-and-charts-in-conversations), each only if [**Allowed network hosts**](#allowed-network-hosts) allows it. | Off | Claude Desktop 19.9903.0 or later |
| **Claude Code** | Makes the [Claude Code command-line tool](/docs/government/deploy-claude-code/configure) available. | Off | Claude Code |
| **Claude for Microsoft 365** | Makes [Claude for Microsoft 365](/docs/government/deploy-microsoft-365/configure), the add-in for Excel, Word, and PowerPoint, available. | Off | Claude for Microsoft 365 |

Turning off **Claude Desktop**, **Claude Code**, or **Claude for Microsoft 365** stops the members the setting applies to from using that application. An organization cannot turn on a product that the tenant has turned off. These switches turn applications off, not accounts, and are not a security boundary: to cut one member off from everything at once, deactivate their account (see [Deactivated users](/docs/government/org-admin/users#deactivated-users)).
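
The rule that a tenant's **Off** wins can be sketched as follows. The function is hypothetical. It assumes that a level with no saved value inherits from the level above, and it leaves out groups and locking.

```python
from typing import Optional


def product_available(default: bool, tenant: Optional[bool], org: Optional[bool]) -> bool:
    """Hypothetical model of one product switch. None means no saved value."""
    if tenant is False:
        return False  # An organization cannot override the tenant's Off.
    # Assumption: the nearest saved value applies, then the default.
    for value in (org, tenant):
        if value is not None:
            return value
    return default


print(product_available(default=True, tenant=False, org=True))   # False
print(product_available(default=False, tenant=True, org=None))   # True
print(product_available(default=False, tenant=True, org=False))  # False
```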

From November 10, 2026, members whose settings give them Cowork get the [**Standard** home](/docs/third-party/claude-desktop/unified-claude#what-users-see-with-unified-claude) in Claude Desktop 4.29.0 or later: turning off Chat or Advanced file analysis has no effect for them. To change the home, use the **Config** page, not `desktopHome` in a device management profile.

Claude Desktop 19.28495.0 or later uses the name tasks for what these pages and the **Config** page call Cowork.

### Turn on export and import between computers

Video: Export and import between computers (1 min 31 s). Narrated with an AI-generated voice, with on-screen captions.

[Transcript](/docs/government/video-walkthroughs#export-and-import-between-computers)

To let members [move their Claude Desktop data to another computer](/docs/government/desktop/import#move-your-data-to-another-computer), go to **Settings > Config > Product availability** in the admin portal, expand [**Export and import between computers**](#export-and-import-between-computers), turn on its switch, and click **Save changes**.

## Sessions and access

| Setting | What it does | Default | Applies to |
| - | - | - | - |
| **Session idle timeout** | How long a member can stay inactive before being signed out, from 15 to 40,320 minutes (28 days). An organization or group can only shorten the tenant's value, or the default when the tenant has none. Tenants that were using the earlier 24-hour default kept it as a saved value of 1,440 minutes. | 720 minutes (12 hours) | All products |
| **Maximum session length** | The longest a member can stay signed in, even while active, before they have to sign in again, from 60 to 525,600 minutes (365 days). Each level can set or shorten the maximum but not lengthen it past what the level above allows. | No maximum | All products |
| [**Allowed network hosts**](#allowed-network-hosts) | A list of hostnames that tools may reach, for example to install packages or fetch web pages. | **None listed** | Claude Desktop, Claude Code |
| **IPv6 in the sandbox** | Lets tools in the sandbox [reach IPv6-only hosts](/docs/third-party/claude-desktop/configuration#workspacevmipv6enabled) through the computer's own IPv6 connection. **Allowed network hosts** still applies. | Off | Claude Desktop 1.52386.0 or later on macOS and Windows |
| [**Allowed workspace folders**](#allowed-workspace-folders) | Which folders members can pick as a project folder in Claude Desktop. | **Any folder** | Claude Desktop |
| **Block reads outside workspace folders** | Stops Claude's file tools in Code sessions in Claude Desktop from reading files outside the session's project folder and any folders listed in **Allowed workspace folders**. Its effect on the shell commands Claude runs [differs by operating system](/docs/third-party/claude-desktop/code-sandbox#where-the-sandbox-runs). | Off | Claude Desktop 1.46388.1 or later |
| **Attach files to chat**, on the **Microsoft 365 features** card | Lets members attach files to chat by picking, dragging, or pasting them. | On | Claude for Microsoft 365 |
| **Accept all edits**, on the **Microsoft 365 features** card | Lets members switch to **Accept all edits**, where Claude makes most edits to the open file without asking. Turning it off also turns off **Skip all permissions**. | On | Claude for Microsoft 365 |
| **File access rules (Microsoft 365)** | Rules that block Claude on files with chosen Microsoft Purview sensitivity labels, or block attaching them. On a blocked file, members see "Claude is unavailable for this document". A rule can **Block** matching files or **Allow only matching files**. If the add-in cannot read a file's label, the file counts as blocked for every feature that has a rule covering it. | None | Claude for Microsoft 365 |
| **Request headers (Claude for Microsoft 365)** | Extra headers Claude for Microsoft 365 sends with each request to Claude. Each member's add-in receives them. Headers are hidden after you save them. | None | Claude for Microsoft 365 |

**Maximum session length** always counts from when the member originally signed in. A session that is already older than a new maximum therefore ends when it [picks up the change](/docs/government/config/overview#when-changes-take-effect), and the member is prompted to sign in again. Your identity provider decides whether that sign-in asks the member to authenticate again or passes them straight through.
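
The two session limits can be sketched as below. The function names are hypothetical. Because a lower level can only shorten a limit, the sketch takes the shorter value.

```python
from datetime import datetime, timedelta, timezone
from typing import Optional

DEFAULT_IDLE_MINUTES = 720  # 12 hours, the default idle timeout.


def idle_timeout(tenant: Optional[int], lower: Optional[int]) -> int:
    """Hypothetical helper. `lower` is an organization or group value."""
    ceiling = DEFAULT_IDLE_MINUTES if tenant is None else tenant
    # The lower level can only shorten the tenant's value or the default.
    return ceiling if lower is None else min(ceiling, lower)


def max_session(*levels: Optional[int]) -> Optional[int]:
    """Hypothetical helper: the shortest saved maximum, or None for no maximum."""
    saved = [value for value in levels if value is not None]
    return min(saved) if saved else None


def past_maximum(signed_in: datetime, now: datetime, maximum: Optional[int]) -> bool:
    """Counts from the original sign-in, not from when the setting changed."""
    if maximum is None:
        return False
    # True for a session that is already older than the maximum.
    return now - signed_in > timedelta(minutes=maximum)


signed_in = datetime(2026, 1, 5, 8, 0, tzinfo=timezone.utc)
now = signed_in + timedelta(hours=10)
print(idle_timeout(tenant=None, lower=1440))                   # 720
print(past_maximum(signed_in, now, max_session(1440, 480)))    # True
```

In the last line, an organization's 480-minute maximum ends a 10-hour-old session even though the tenant allows 1,440 minutes.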

If members are asked to sign in more often than you intend, check which level set their **Session idle timeout** and **Maximum session length**. On the **Config** page, select [**Compare config across levels**](/docs/government/config/overview#comparing-settings-across-levels) and choose a member to see each level's value and the one that applies to them. [How long sessions last](/docs/government/account/sessions#how-long-sessions-last) lists other reasons members are asked to sign in.
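
**File access rules (Microsoft 365)** treat an unreadable label as blocked wherever a rule applies. One way to picture that is the sketch below, for a single rule. The `Rule` type, the feature names, and the label names are hypothetical.

```python
from dataclasses import dataclass
from typing import FrozenSet, Optional


@dataclass(frozen=True)
class Rule:
    """Hypothetical shape of one rule."""
    feature: str            # Hypothetical names: "use_claude" or "attach".
    mode: str               # "block" or "allow_only".
    labels: FrozenSet[str]  # Sensitivity labels the rule matches.


def is_blocked(rule: Rule, feature: str, label: Optional[str]) -> bool:
    """`label` is None when the add-in cannot read the file's label."""
    if rule.feature != feature:
        return False  # The rule does not cover this feature.
    if label is None:
        return True  # Unreadable label: counts as blocked.
    matches = label in rule.labels
    if rule.mode == "block" and matches:
        return True
    if rule.mode == "allow_only" and not matches:
        return True
    return False


rule = Rule("attach", "block", frozenset({"Restricted"}))  # Hypothetical label.
print(is_blocked(rule, "attach", None))      # True
print(is_blocked(rule, "use_claude", None))  # False
```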

### Allowed network hosts

The list covers:

* [Web fetch and shell commands](/docs/third-party/claude-desktop/configuration#allowedegresshosts) in Chat and Cowork
* [Inline visualizations](#inline-visualizations)
* The [sandboxed shell commands](/docs/government/security/security-and-data-handling#code-in-claude-desktop) of Code sessions on macOS and Linux
* The sandboxed shell commands of the Claude Code command-line tool while [**Shell command sandbox**](#shell-command-sandbox) is **On**

Web search, connectors, and the app's own connections do not use this list.

On Claude Desktop 6.6395.0 or later, the list also limits the Code tab's preview: once your agency has saved a list at any level that applies to a member, even an empty list, previewed pages load content only from the listed hosts and `localhost`. To see whether a saved list applies to a member, look up the member in [**Compare config across levels**](/docs/government/config/overview#comparing-settings-across-levels) and select **Final only**. **Set by** reads **Anthropic default** when your agency has saved no list for them.

Entries are hostnames or wildcard patterns such as `*.example.com`, not IP addresses or ports. They match by name, not by the address a name resolves to. Claude Desktop ignores a name with no dot, such as `intranet`, and a wildcard for a top-level domain, such as `*.gov`, so list each full domain name and its subdomains, as in `example.gov` and `*.example.gov`. The list holds up to 200 entries, including each hostname that **Add package registries** adds.

**Allow all** adds `*`, which allows every host. On macOS and Linux, if the list includes `*` while [**Allowed workspace folders**](#allowed-workspace-folders) is **Any folder**, its default, Claude Desktop does not turn on the [sandbox](/docs/government/security/security-and-data-handling#code-in-claude-desktop) for shell commands in Code sessions.
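
A short script can catch entries that break these rules before you save the list. This is a minimal sketch with hypothetical function names, not the matching that Claude Desktop runs.

```python
import ipaddress
from typing import List, Optional

MAX_ENTRIES = 200


def entry_problem(entry: str) -> Optional[str]:
    """Hypothetical helper: say why an entry would not work, or return None."""
    if entry == "*":
        return None  # Added by Allow all.
    name = entry[2:] if entry.startswith("*.") else entry
    try:
        ipaddress.ip_address(name)
        return "IP address"
    except ValueError:
        pass  # Not an IP address, so keep checking.
    if ":" in name or "/" in name:
        return "port or URL"
    if "." not in name:
        return "no dot, or top-level wildcard"
    return None


def host_allowed(host: str, entries: List[str]) -> bool:
    """Hypothetical helper: match by name only, with no DNS lookup."""
    if len(entries) > MAX_ENTRIES:
        raise ValueError("the list holds up to 200 entries")
    for entry in (e for e in entries if entry_problem(e) is None):
        if entry == "*" or entry == host:
            return True
        # "*.example.gov" is for subdomains; list "example.gov" as its own entry.
        if entry.startswith("*.") and host.endswith(entry[1:]):
            return True
    return False


print(entry_problem("*.gov"))                              # no dot, or top-level wildcard
print(host_allowed("example.gov", ["*.example.gov"]))      # False
print(host_allowed("pkg.example.gov", ["*.example.gov"]))  # True
```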

### Allowed workspace folders

Subfolders of a listed folder are included. To allow no folders, check **Block all workspace folders**. Claude can then still work in Chat and Cowork, in folders it creates inside its own sandbox. The setting does not stop the shell commands Claude runs in a Code session from reading files elsewhere on the device. [Code in Claude Desktop](/docs/government/security/security-and-data-handling#code-in-claude-desktop) describes what confines those commands on each operating system.

* **Windows and Mac**: a list with only Windows entries leaves Mac users with no allowed folder, so include a Mac path as well, or one that starts with `~`, which stands for each member's home folder on both Windows and Mac.
* **Synced folders**: on Windows, `~/Documents` refers to the local Documents folder in the user profile, not one redirected to OneDrive. For that one, use [a variable](/docs/third-party/claude-desktop/configuration#allowedworkspacefolders) such as `%OneDriveCommercial%` or `%OneDrive%`. For Code sessions and other work that creates many files, consider listing a local folder that is not synced, such as `~/ClaudeWork`.
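
The sketch below shows why a `~` entry works on both systems while a Windows-only entry does not. The helpers, paths, and user name are hypothetical. It compares paths as written, and it does not expand variables such as `%OneDrive%` or resolve `..` and symbolic links.

```python
from pathlib import PurePath, PurePosixPath, PureWindowsPath
from typing import List, Optional


def expand(entry: str, home: PurePath) -> PurePath:
    """Hypothetical helper: replace a leading ~ with the member's home folder."""
    if entry == "~" or entry.startswith("~/"):
        return home.joinpath(*entry.split("/")[1:])
    return type(home)(entry)


def folder_allowed(folder: str, entries: Optional[List[str]], home: PurePath) -> bool:
    """None stands for Any folder; an empty list stands for Block all."""
    if entries is None:
        return True
    target = type(home)(folder)
    for entry in entries:
        base = expand(entry, home)
        # A listed folder and its subfolders are allowed.
        if target == base or base in target.parents:
            return True
    return False


mac_home = PurePosixPath("/Users/ana")         # Hypothetical member.
win_home = PureWindowsPath(r"C:\Users\ana")    # Hypothetical member.
print(folder_allowed("/Users/ana/ClaudeWork/app", [r"C:\Work"], mac_home))         # False
print(folder_allowed("/Users/ana/ClaudeWork/app", ["~/ClaudeWork"], mac_home))     # True
print(folder_allowed(r"C:\Users\ana\ClaudeWork\app", ["~/ClaudeWork"], win_home))  # True
```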

## Claude Code

Claude for Government delivers these settings to the command-line tool after a member signs in. In Claude Desktop 2.9939.2 or later, they can also reach Code sessions. While Claude Code is in [early access](/docs/government/deploy-claude-code/configure), this section of the **Config** page appears only once your agency has access.

| Setting | What it does | Default | Applies to |
| - | - | - | - |
| **Blocked shell commands** | Command names, such as `curl` or `ssh`, that Claude Code applies as [deny rules](https://code.claude.com/docs/en/permissions#bash) for its Bash and PowerShell tools. | None blocked | Claude Code |
| **Managed hooks** | [Hooks](https://code.claude.com/docs/en/hooks) that run in every member's Claude Code sessions, such as a command that writes an audit record after a tool use. | None | Claude Code |
| **Member-added hooks** | Whether hooks and custom status lines that members set up in their own or their projects' settings run as well. Managed hooks still run, and in Claude Desktop so do hooks inside plugins. | **Blocked** | Claude Code |
| **Plugin sources** | Which [marketplaces](https://code.claude.com/docs/en/plugins/org#restrict-what-users-can-install) members can install Claude Code plugins from: **None**, **Approved sources only** with an **Approved plugin sources** list, or **Any source** with a **Blocked plugin sources** list. | **None** | Claude Code |
| **Sideloaded plugins** | Whether members can load plugins, agents, or connector files with a command-line flag. | **Blocked** | Claude Code command-line tool |
| **Minimum Claude Code version** | Claude Code below this version does not start and tells the member to update. | No minimum | Claude Code |
| **Maximum Claude Code version** | Claude Code above this version does not start. | No maximum | Claude Code command-line tool |
| **Opening from the browser** | Whether Claude Code sets itself up to open from links in web pages and editors, with a prompt filled in. | **Blocked** | Claude Code |
| **Shell command sandbox** | Turns [Claude Code's sandbox](/docs/government/security/security-and-data-handling#code-in-claude-desktop) on or off. **On** takes effect in the command-line tool on macOS, Linux, and WSL devices that can run the sandbox, and holds sandboxed shell commands to [**Allowed network hosts**](#allowed-network-hosts). On a device that cannot run the sandbox, shell commands can run outside it. | **Left to the device** | Claude Code |

Two switches under [Integrations](#integrations) narrow **Any source**:

* While **Let members add plugin marketplaces** is off, members install only from marketplaces the **Approved plugin sources** list allows.
* While **Let members add their own plugins** is off, members cannot add their own marketplace from a file or folder on their machine.
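
Taken together, **Plugin sources** and the two switches can be sketched as one check. The function, mode names, and marketplace names are hypothetical.

```python
from typing import Set


def can_install(
    marketplace: str,
    mode: str,                    # Hypothetical names: "none", "approved_only", "any".
    approved: Set[str],           # Marketplaces the Approved plugin sources list allows.
    blocked: Set[str],            # Marketplaces the Blocked plugin sources list blocks.
    add_marketplaces: bool,       # Let members add plugin marketplaces.
    add_own_plugins: bool,        # Let members add their own plugins.
    own_local: bool = False,      # Member's own marketplace from a file or folder.
) -> bool:
    """Hypothetical model."""
    if mode == "none":
        return False
    if mode == "approved_only":
        return marketplace in approved
    # Any source: start from the blocked list, then apply both switches.
    if marketplace in blocked:
        return False
    if not add_marketplaces and marketplace not in approved:
        return False
    if own_local and not add_own_plugins:
        return False
    return True


# With both switches at their default of off, Any source allows only approved entries.
print(can_install("community", "any", {"agency"}, set(), False, False))  # False
print(can_install("agency", "any", {"agency"}, set(), False, False))     # True
```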

Settings in other categories govern Claude Code too, such as **Scheduled tasks** under [Product availability](#product-availability) and **Member-added connectors** under [Integrations](#integrations).

## Claude behavior

| Setting | What it does | Default | Applies to |
| - | - | - | - |
| **Organization instructions** | Instructions Claude follows for everyone in your organization, in every product. | None | All products |

Organization instructions guide how Claude responds, but they are not an enforced restriction. Members do not see the instructions in their applications. Instructions set at the organization level replace the tenant's instructions for that organization rather than adding to them. A change takes effect from each member's next message.

## Appearance

| Setting | What it does | Default | Applies to |
| - | - | - | - |
| **Claude Desktop banner** | A persistent banner shown at the top of Claude Desktop. | Off | Claude Desktop |
| **Show the Claude for Government Web import banner** | Shows a banner on Claude Desktop's home screen inviting members to [import their conversations and projects from Claude for Government Web](/docs/government/desktop/import). Members see the banner only in organizations where Anthropic has enabled the import. | Off | Claude Desktop 2.9939.2 or later |

The system-use notification shown at sign-in is separate from the **Claude Desktop banner**. It is fixed text and cannot be edited.

## Integrations

These cards and settings cover connectors, plugins, and the tools Claude can use.

| Setting | What it does | Default | Applies to |
| - | - | - | - |
| **Web search** | Lets Claude search the web. Turning it on asks you to acknowledge a short description of [how search works](/docs/government/security/security-and-data-handling#web-search-and-web-fetch). | Off | Claude Desktop, Claude Code |
| **Require approval for each search** | Requires approval each time Claude uses web search. When this is off, each member chooses whether to approve each search or allow searches automatically. | On | Claude Desktop, Claude Code |
| **Microsoft 365** | The Microsoft 365 connector, which is separate from the Claude for Microsoft 365 add-in, lets members reach [your agency's Microsoft 365 content](/docs/government/connectors/microsoft-365), including SharePoint, OneDrive, Outlook, and Teams, from Claude Desktop. Each member signs in with their own Microsoft account. | Off until you enter a **Tenant ID** and **Client ID** | Claude Desktop |
| **Connectors** | [Connectors](/docs/government/connectors/overview) that let Claude reach your systems. Each is defined once and applied to the products you choose. | None | All products |
| **Member-added connectors**, on the **Connectors** card | Which other connectors members can use in Claude Code, beyond web search and the ones you add: **None**, **Only these** with an **Allowed connectors** list, or **Any connector**. | **None** | Claude Code, Claude Desktop 2.2553.0 or later |
| **Blocked connectors**, under **Any connector** | Connectors to block in Claude Code. Entries by server URL also apply to plugins' servers in Claude Desktop. An entry by **Server name** matches [the name a connector is given](https://code.claude.com/docs/en/managed-mcp#how-servername-entries-match), not the server it reaches. | None | Claude Code, Claude Desktop 2.16120.0 or later |
| **Plugins** | [Plugin packages](/docs/government/config/plugins-and-connectors) you upload and deliver to members in Claude Desktop. | None | Claude Desktop |
| **Let members add plugin marketplaces** | Lets members add plugin marketplaces and install plugins from them. While it is off, it also narrows [**Plugin sources**](#plugin-sources) in Claude Code, and Claude Desktop 2.16120.0 or later hides marketplaces that members added earlier. | Off | Claude Desktop 1.37937.0 or later, Claude Code |
| **Let members add their own plugins** | Lets members upload plugin files or have Claude create a plugin for them. While it is off, it also narrows [**Plugin sources**](#plugin-sources) in Claude Code. Plugins that members uploaded or created earlier stay installed. | Off | Claude Desktop 1.37937.0 or later, Claude Code |
| **Let members add their own connectors** | Lets members add connectors of their own in Claude Desktop, as local MCP servers under **Settings > Developer**. While the switch is off, Claude Desktop ignores connectors that members already added under **Developer**. | Off | Claude Desktop |
| **Let members create skills** | Lets members [create or upload skills](/docs/third-party/claude-desktop/configuration#skillcreationenabled) of their own. In Claude Desktop they use [**Create a plugin** and **Upload plugin**](/docs/government/desktop/skills#create-and-manage-skills), which add only skills while **Let members add their own plugins** is off. Skills that members already made keep working. | On | Claude Desktop 1.25927.0 or later, Claude for Microsoft 365 |
| **Web fetch** | Lets Claude fetch web pages. See [**Allowed network hosts**](#allowed-network-hosts). | On | Claude Desktop, Claude Code |
| **Require approval for each fetch** | Requires approval each time Claude uses web fetch. When this is off, fetches in Chat and Cowork run without asking, and Code sessions follow [Claude Code's usual permission rules](https://code.claude.com/docs/en/permissions). On Claude Desktop 5.11492.0 or later, members can still [set **Web fetch** to Always ask or Blocked for themselves](/docs/third-party/claude-desktop/web-tools#user-settings-for-web-tools). | Off | Claude Desktop, Claude Code |
| **Shell commands** | Lets Claude run shell commands during tasks. Turning this off also turns off **Advanced file analysis in Chat**. | On | Claude Desktop, Claude Code |
| **Require approval for each command** | In Claude Desktop, asks the member before Claude uses its shell tool. When this is off, commands [can run without asking](/docs/government/security/security-and-data-handling#approvals-and-auto-mode). | Off | Claude Desktop, Claude Code |
| **Terminal panel tools** | Lets Claude run commands in the Code tab's Terminal panel in Claude Desktop. These commands [run as the user outside of Claude's sandbox](/docs/government/security/security-and-data-handling#code-in-claude-desktop). Turning off **Shell commands** turns these tools off as well. On macOS and Linux, Claude Desktop 4.23118.0 or later limits Claude to reading the panel in local sessions wherever **Allowed network hosts** or **Allowed workspace folders** restricts access. | On | Claude Desktop |
| **Bypass-permissions mode** | Whether members can use the mode that skips permission prompts: bypass-permissions mode in Claude Code, **Skip all permissions** in Claude for Microsoft 365. | **Blocked** | Claude Code where your agency has its [section](#claude-code), Claude Desktop 1.46388.1 or later, Claude for Microsoft 365 where it has the [**Microsoft 365 features**](#microsoft-365-features) card |
| **Auto mode** | Whether members can switch to [Auto mode](https://code.claude.com/docs/en/permission-modes). [Approvals and Auto mode](/docs/government/security/security-and-data-handling#approvals-and-auto-mode) says which sessions start in it. | **Blocked** | Claude Code, Claude Desktop |

* **Member-added connectors**: in Claude Desktop, this setting also governs connectors delivered inside plugins. A plugin's connector can connect only under **Any connector**, or when it is listed under **Only these** (by server URL, in Chat and Cowork).
* **Member-added connectors** and **Auto mode** take effect once your agency has the [**Claude Code**](#claude-code) section.
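
For a plugin's connector in Chat or Cowork, these rules and the **Blocked connectors** list can be sketched as follows. The function and mode names are hypothetical.

```python
def plugin_connector_allowed(
    mode: str,             # Hypothetical names: "none", "only_these", "any".
    listed_allowed: bool,  # Listed in Allowed connectors by server URL.
    listed_blocked: bool,  # Listed in Blocked connectors by server URL.
) -> bool:
    """Hypothetical model."""
    if mode == "any":
        return not listed_blocked
    if mode == "only_these":
        return listed_allowed
    return False  # None, the default.


print(plugin_connector_allowed("none", True, False))        # False
print(plugin_connector_allowed("only_these", True, False))  # True
print(plugin_connector_allowed("any", False, True))         # False
```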

## Compliance and telemetry

These settings cover usage telemetry export to your own collector and Claude Desktop updates.

| Setting | What it does | Default | Applies to |
| - | - | - | - |
| [**Telemetry endpoint**](#telemetry-endpoint) | The base address of your [OpenTelemetry](https://opentelemetry.io/) collector, such as `https://otel-collector.example.gov:4318`. Each product adds its own paths and sends OTLP over HTTP, not gRPC, directly from members' devices, so the collector must be reachable from their networks. | Empty, which turns telemetry off | All products |
| **Telemetry headers** | Headers each product sends with every telemetry request, such as an Authorization header carrying your collector's token. Each member's app receives these headers and sends its telemetry directly, so use a credential that can only send data to your collector. | None | All products |
| **Telemetry content capture** | [Content](/docs/third-party/claude-desktop/telemetry#content-capture) each product adds to the telemetry it sends to your collector: **Prompts**, **Claude's responses**, **Tool inputs**, **Tool results**, and **Full requests and responses**. Captured content goes only to your collector and is never sent to Anthropic. | No content captured | All products |
| **Application event level (Claude Desktop)** | How much of [Claude Desktop's own event log](/docs/third-party/claude-desktop/configuration#otlpdesktoploglevel) is sent to your collector, in addition to usage telemetry: **Off**, **Errors only**, **Warnings and errors**, **Informational**, or **Debug**. | **Errors only** | Claude Desktop |
| **Telemetry resource attributes** | Labels added to every telemetry record each product sends, such as your agency or environment name, so your collector can tell where each record comes from. | Not set | All products |
| **Telemetry traces** (beta) | Adds [traces](/docs/third-party/claude-desktop/telemetry#traces-beta), so that the events of one request can be followed together. Traces carry message and tool content only for the categories selected in **Telemetry content capture**. | Off | All products; Claude Desktop 1.22209.0 or later |
| **Block automatic updates** | Stops Claude Desktop from downloading and installing updates automatically. Turn this on only if your organization distributes Claude Desktop updates itself. For devices where no member is signed in, and for Linux, see [Automatic updates](/docs/government/deploy-desktop/configure#automatic-updates). | Off | Claude Desktop on macOS and Windows |
| **Check for updates on releases.claude.com** | Makes Claude Desktop [check for updates on `releases.claude.com`](/docs/third-party/claude-desktop/configuration#updateviaupdateshost) instead of `api.anthropic.com`. If your network blocks `api.anthropic.com` and you leave automatic updates on, turn this on and allow `releases.claude.com` for the check and `downloads.claude.ai` for new versions. | Off | Claude Desktop 1.26832.0 or later |
| **Restart deadline for updates** | How long a downloaded update can wait before Claude Desktop restarts to install it, from 1 to 72 hours. | [Claude Desktop's default](/docs/third-party/claude-desktop/configuration#autoupdaterenforcementhours) | Claude Desktop |
| **Restart deadline for configuration changes** | How long a member can put off restarting Claude Desktop after the app detects a configuration change, from 0 to 336 hours (14 days). | [Claude Desktop's default](/docs/third-party/claude-desktop/configuration#relaunchenforcementhours) | Claude Desktop 1.40609.0 or later |

* **Telemetry headers**: the headers you enter replace all of the saved ones when you save, so enter every header again when you add or change one.
* **Telemetry content capture**: **Tool results** adds tool output only while **Telemetry traces** is on. **Full requests and responses** can carry tool output with traces on or off.
* **Application event level (Claude Desktop)**: at **Informational** and **Debug**, the application events also cover each conversation's title, but the title text is sent only when **Prompts** is selected in **Telemetry content capture**.
* **Telemetry resource attributes**: a list set at an organization or group replaces the inherited list, so repeat any attributes that should still apply.
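
The notes above can be read as three small rules, sketched here to help review a configuration before saving it. The function names and attribute values are hypothetical, and the sketch assumes **Telemetry endpoint** is set.

```python
from typing import Dict, Optional, Set


def tool_output_may_be_sent(capture: Set[str], traces_on: bool) -> bool:
    """Hypothetical helper: can tool output reach the collector?"""
    if "Full requests and responses" in capture:
        return True  # Can carry tool output with traces on or off.
    return "Tool results" in capture and traces_on


def title_text_sent(event_level: str, capture: Set[str]) -> bool:
    """Hypothetical helper: is a conversation's title text sent?"""
    return event_level in {"Informational", "Debug"} and "Prompts" in capture


def effective_attributes(
    inherited: Dict[str, str], own: Optional[Dict[str, str]]
) -> Dict[str, str]:
    """Hypothetical helper: a saved list replaces the inherited one, with no merge."""
    return dict(inherited if own is None else own)


tenant = {"agency": "example", "environment": "prod"}  # Hypothetical attributes.
print(tool_output_may_be_sent({"Tool results"}, traces_on=False))  # False
print(effective_attributes(tenant, {"office": "field"}))           # {'office': 'field'}
```

In the last line, the organization loses `agency` and `environment` because it did not repeat them.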

### Telemetry endpoint

Once a member has signed in and the app has loaded their configuration from Claude for Government, the app takes its telemetry settings from that configuration alone and ignores any set on the device itself. Claude Desktop keeps working when the collector refuses requests or cannot be reached, and members see no error. For what the collector must accept, and how to confirm that telemetry is arriving, see [Set up the export](/docs/third-party/claude-desktop/telemetry-export#set-up-the-export). For Claude for Microsoft 365, the collector must also accept [cross-origin requests from your Claude for Government host](/docs/government/deploy-microsoft-365/configure#before-you-begin).

To send a credential to your collector, enter it in [**Telemetry headers**](#telemetry-headers). Claude for Government does not deliver `otlpHeadersHelper` or `otlpAuthMode`, the keys that [Set up the export](/docs/third-party/claude-desktop/telemetry-export#set-up-the-export) lists for a credential.
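
Because members see no error when the collector is unreachable, it can help to test it from a device on their network. This minimal sketch posts an empty OTLP/HTTP logs request. The function names are hypothetical, and it assumes your collector accepts JSON at `/v1/logs`, the OTLP default path for logs, which may differ from what each product sends.

```python
import urllib.error
import urllib.request
from typing import Dict


def build_probe(endpoint: str, headers: Dict[str, str]) -> urllib.request.Request:
    """Hypothetical helper: an OTLP/HTTP logs request with no records in it."""
    # Assumption: the collector accepts JSON at the default OTLP logs path.
    return urllib.request.Request(
        endpoint.rstrip("/") + "/v1/logs",
        data=b'{"resourceLogs": []}',
        headers={**headers, "Content-Type": "application/json"},
        method="POST",
    )


def probe(endpoint: str, headers: Dict[str, str], timeout: float = 5.0) -> str:
    """Hypothetical helper: report the HTTP status, or why the request failed."""
    try:
        with urllib.request.urlopen(build_probe(endpoint, headers), timeout=timeout) as reply:
            return f"HTTP {reply.status}"
    except urllib.error.HTTPError as err:
        return f"HTTP {err.code}"  # Reached, but refused, such as a rejected token.
    except OSError as err:
        return f"unreachable: {err}"  # DNS, TLS, connection, or timeout failure.
```

Call it with the values you entered, for example `probe("https://otel-collector.example.gov:4318", {"Authorization": "Bearer YOUR_TOKEN"})`, where the token format is an assumption about your collector. The check does not test cross-origin requests.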

Each record [identifies the member](/docs/third-party/claude-desktop/telemetry-export#user-attribution). See what [Claude Desktop](/docs/cowork/monitoring#events), [Claude for Microsoft 365](/docs/office-agents/opentelemetry#what-the-collector-receives), and [Claude Code](https://code.claude.com/docs/en/monitoring-usage) send.

## Admin Console

Only tenant administrators can change **Let organizations manage their own seat tiers** and **Compliance API**, which are read-only for organization owners.

| Setting | What it does | Default | Applies to |
| - | - | - | - |
| **Let organizations manage their own seat tiers** | Lets organization owners create and edit self-managed seat tiers on the [Tiers](/docs/government/org-admin/seat-tiers) page, in addition to the Anthropic-managed ones. When it is off, the **Reset usage limits** action on the [Users](/docs/government/org-admin/users) page is also unavailable. | On | Admin Console |
| **Compliance API** | Controls whether the [Compliance API](/docs/government/org-admin/compliance-api) is available. When this is off, requests are refused and existing keys stay listed so you can revoke them. | On | Admin Console |
| **Organization Analytics connector** | Makes the Organization Analytics connector available to organization owners in Claude Desktop. When this is off, requests to it are refused. | Off | Claude Desktop |
| **Analytics API** | Controls whether the [Analytics API](/docs/government/org-admin/analytics-api) is available to an organization's keys. When this is off, their requests are refused and existing keys stay listed so you can revoke them. Saving this as off for an organization can also [exclude it from tenant usage keys](/docs/government/tenant-admin/usage-keys#organizations-that-a-tenant-usage-key-reads). | Off | Admin Console |
| **Tenant usage keys** | Lets tenant administrators create [keys that read usage and estimated cost across organizations](/docs/government/tenant-admin/usage-keys). Saving this as off for an organization [excludes it from what the keys read](/docs/government/tenant-admin/usage-keys#organizations-that-a-tenant-usage-key-reads), unless the tenant has locked this on. Turning this off doesn't hide the organization's usage from tenant administrators. | Off | Admin Console |
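
The exclusion rule for **Tenant usage keys** can be sketched as follows. The function is hypothetical. It assumes that an organization with no saved value stays included, and it leaves out **Analytics API**, which can also exclude an organization.

```python
from typing import Optional


def excluded_by_usage_keys_setting(org_saved: Optional[bool], tenant_locked_on: bool) -> bool:
    """Hypothetical model. None means the organization has no saved value."""
    if tenant_locked_on:
        return False  # The tenant's lock keeps the organization included.
    # Assumption: only a value saved as off excludes the organization.
    return org_saved is False


print(excluded_by_usage_keys_setting(False, tenant_locked_on=False))  # True
print(excluded_by_usage_keys_setting(False, tenant_locked_on=True))   # False
```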